# Acme Insurance — Auto Claims Adjudication Manual (Internal)

**Document ID:** CLM-ADJ-2024.3
**Effective Date:** January 1, 2024
**Classification:** Internal Use Only — Claims Operations
**Supersedes:** CLM-ADJ-2023.2

---

## Section 1: Coverage Types & Definitions

### 1.1 Collision Coverage (COV-COLL)
Collision coverage indemnifies the insured for direct physical damage to the covered vehicle resulting from impact with another vehicle or object, or from upset (rollover). Collision applies regardless of fault. Payment is subject to the policy deductible and is capped at Actual Cash Value (ACV) of the vehicle immediately prior to loss. Collision does **not** cover mechanical failure, damage from animals, or damage from falling objects — these fall under Comprehensive.

### 1.2 Comprehensive Coverage (COV-COMP)
Comprehensive (also "Other Than Collision") covers direct physical damage from causes other than collision, including: theft, vandalism, fire, flood, hail, windstorm, falling objects, contact with a bird or animal, and glass breakage. Comprehensive is subject to its own deductible (which may differ from the collision deductible). Glass-only claims may be handled under the separate Glass endorsement (see 1.7) if elected.

### 1.3 Liability Coverage (COV-LIAB)
Liability coverage pays sums the insured becomes legally obligated to pay as damages because of bodily injury (BI) or property damage (PD) to third parties arising out of the ownership, maintenance, or use of the covered auto. Liability is written on a split-limit basis (e.g., 100/300/50 = $100k per person BI / $300k per accident BI / $50k per accident PD) or combined single limit (CSL). Liability does **not** cover damage to the insured's own vehicle or injuries to the named insured.
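
A minimal sketch of how a split limit caps payment, using the 100/300/50 example. The function name and the damage amounts are hypothetical, and the sketch does not address how a capped per-accident total is divided among claimants.

```python
def split_limit_payment(bi_damages, pd_damages, per_person, per_accident, pd_limit):
    """Hypothetical helper: return (BI payable, PD payable) in whole dollars."""
    # Cap each injured person's damages at the per-person limit first.
    bi_capped = sum(min(amount, per_person) for amount in bi_damages)
    # Then cap the BI total per accident; PD has its own separate limit.
    return min(bi_capped, per_accident), min(pd_damages, pd_limit)


# Illustrative loss: four BI claimants and $62,000 of property damage.
print(split_limit_payment([150_000, 90_000, 80_000, 60_000], 62_000,
                          100_000, 300_000, 50_000))  # (300000, 50000)
```

The per-person cap reduces the BI total to $330,000, and the per-accident cap then reduces it to $300,000.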

### 1.4 Uninsured / Underinsured Motorist (COV-UM / COV-UIM)
UM coverage compensates the insured and resident family members for bodily injury caused by an at-fault driver who carries no liability insurance, or by a hit-and-run driver. UIM applies when the at-fault driver's liability limits are insufficient to cover the insured's damages. UM/UIM limits cannot exceed the policy's own BI liability limits. UMPD (property damage) is available in select states and carries a statutory deductible of $200–$300 depending on jurisdiction.

### 1.5 Personal Injury Protection (COV-PIP)
PIP (no-fault coverage) pays first-party medical expenses, lost wages, and essential services regardless of fault, up to the elected limit. Standard PIP limits are $2,500 / $5,000 / $10,000 with state-mandated minimums in no-fault jurisdictions (e.g., FL $10,000, MI unlimited medical under legacy policies, NY $50,000). PIP wage loss is capped at 80% of gross weekly wages, subject to a per-week maximum of $500 unless higher limits are endorsed.
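
The two wage-loss caps can be sketched as follows. The function name and wage figures are hypothetical, and rounding half-up to the cent is an assumption.

```python
from decimal import Decimal, ROUND_HALF_UP


def pip_weekly_wage_benefit(gross_weekly, weekly_max=Decimal("500")):
    """Hypothetical helper: pass a larger weekly_max if a higher limit is endorsed."""
    benefit = min(gross_weekly * Decimal("0.80"), weekly_max)
    # Assumption: round half-up to the cent.
    return benefit.quantize(Decimal("0.01"), rounding=ROUND_HALF_UP)


print(pip_weekly_wage_benefit(Decimal("550")))  # 440.00
print(pip_weekly_wage_benefit(Decimal("900")))  # 500.00
```

With the standard limit, the $500 maximum is reached at gross weekly wages of $625.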

### 1.6 Rental Reimbursement (COV-RENT)
Rental reimbursement pays for a substitute vehicle while the covered auto is being repaired for a covered loss. Standard limits are $30/day, $900 aggregate; enhanced limits of $50/day, $1,500 aggregate are available by endorsement. Rental begins on the date the vehicle is delivered to the repair facility (or the date of the theft report for a total theft) and ends at the earliest of repair completion, ACV settlement, or exhaustion of the aggregate limit.
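
A minimal sketch of the daily and aggregate limits working together. The function name, dates, and rental rate are hypothetical; not counting the end date as a billable day is an assumption.

```python
from datetime import date


def rental_payable(start, repair_done, acv_settled, daily_rate,
                   daily_limit=30, aggregate=900):
    """Hypothetical helper: dollars payable; pass None for an event that has not occurred."""
    end_dates = [d for d in (repair_done, acv_settled) if d is not None]
    if not end_dates:
        raise ValueError("need a repair completion or ACV settlement date")
    # Assumption: the end date itself is not billed.
    days = (min(end_dates) - start).days
    # Capping at the aggregate models exhaustion of the limit.
    return min(days * min(daily_rate, daily_limit), aggregate)


print(rental_payable(date(2024, 3, 1), date(2024, 3, 19), None, 42))  # 540
print(rental_payable(date(2024, 3, 1), date(2024, 4, 20), None, 42))  # 900
```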

### 1.7 Full Glass Coverage (COV-GLASS)
The Full Glass endorsement waives the comprehensive deductible for glass-only damage (windshield, side windows, rear glass, sunroof). Repair (chip fill) is preferred over replacement when damage is smaller than a dollar bill and outside the driver's primary sight line. OEM glass is authorized only when the vehicle is under 2 model years old or when ADAS recalibration requires OEM per manufacturer spec.

---

## Section 2: Claim Intake & Documentation Requirements

### 2.1 Universal Intake Requirements (All Claim Types)
Every First Notice of Loss (FNOL) must capture:
- Policy number and named insured verification
- Date, time, and location of loss
- Description of loss facts in the insured's own words (recorded statement preferred for losses >$5,000)
- Police report number if law enforcement responded
- Names, contact information, and insurance information for all involved parties and witnesses
- Photos of damage (minimum 4 angles for vehicle damage; scene photos if available)
- Confirmation that coverage was in force on the date of loss (system-verified)

### 2.2 Collision & Comprehensive — Additional Documentation
- Repair estimate from a licensed facility (Acme Direct Repair Program shop preferred) or independent appraisal
- Vehicle title or registration confirming ownership/insurable interest
- Lienholder information if financed
- Odometer reading and photo of odometer
- For theft: police report (mandatory), all keys/fobs, and completed Affidavit of Vehicle Theft (form CLM-118)
- For vandalism: police report if damage exceeds $1,000
- For hail/weather: NOAA storm verification for the loss date and ZIP code

### 2.3 Liability (Third-Party) — Additional Documentation
- Claimant's demand letter or itemized damages
- Claimant vehicle repair estimate and photos
- For BI: medical records, bills, and wage-loss documentation with signed HIPAA authorization (form CLM-204)
- Recorded statements from insured driver, claimant, and independent witnesses
- Scene diagram and police report
- ISO ClaimSearch run on all claimant parties

### 2.4 UM/UIM — Additional Documentation
- Proof of the tortfeasor's uninsured or underinsured status (DMV FR letter, carrier denial, or declarations page showing limits)
- For hit-and-run: police report filed within 24 hours of loss (mandatory — no exceptions)
- Physical contact evidence for hit-and-run UMPD (where required by state)
- All BI documentation per Section 2.3

### 2.5 PIP — Additional Documentation
- Completed Application for Benefits (form CLM-PIP-01) within 30 days of loss
- Attending physician's report and treatment plan
- Itemized medical bills with CPT/ICD-10 coding
- Employer wage verification (form CLM-PIP-02) for lost-wage claims
- Independent Medical Examination (IME) may be required after $5,000 in billed medical or 90 days of treatment

### 2.6 Rental & Glass — Additional Documentation
- Rental: rental agreement and final invoice; proof of covered primary loss
- Glass: photo of damage, VIN photo, invoice from glass vendor showing NAGS part numbers

### 2.7 Recorded Statement Standards
Recorded statements are taken by the assigned adjuster, not intake staff, and must follow the approved question outline (CLM-RS-OUTLINE-v6). Begin every recording with the date, time, parties present, and confirmation that the party consents to recording. Do not ask leading questions on liability facts. For any loss with SIU indicators (Section 5) or estimated indemnity >$25,000, statements must be taken from the insured driver, all claimant drivers, and at least one independent witness where available. Transcripts are ordered when the file is in litigation or referred to SIU, or when the statement contains a material admission. If a party refuses to give a recorded statement, document the refusal verbatim, send the Cooperation Clause reminder letter (CORR-COOP-02), and diary the file for 10 days; a second refusal on a first-party claim supports a reservation of rights under the Duties After Loss condition.

### 2.8 Proof of Loss
A sworn Proof of Loss (form CLM-POL-9) is required on: all first-party claims >$10,000, all theft claims regardless of amount, and any claim where SIU has been consulted. The insured has 60 days from written request to return the executed form. Failure to return a demanded Proof of Loss is a defense to payment but does **not** support outright denial without a second written demand and Claims Legal review.
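
The requirement test and return deadline can be sketched as below. The function names and dates are hypothetical, and counting the 60 days as calendar days is an assumption.

```python
from datetime import date, timedelta


def proof_of_loss_required(first_party, amount, is_theft, siu_consulted):
    """Hypothetical helper: True when form CLM-POL-9 is required."""
    # The $10,000 test applies only to first-party claims and is strict (>).
    return (first_party and amount > 10_000) or is_theft or siu_consulted


def proof_of_loss_due(written_request):
    # Assumption: 60 calendar days from the written request.
    return written_request + timedelta(days=60)


print(proof_of_loss_required(True, 10_000, False, False))  # False
print(proof_of_loss_required(True, 2_000, True, False))    # True
print(proof_of_loss_due(date(2024, 3, 1)))                 # 2024-04-30
```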

---

## Section 3: Payout Calculation Rules

### 3.1 Deductible Application
The deductible is subtracted from the gross covered loss **before** payment. Deductibles apply per occurrence, not per vehicle part. If a single occurrence damages two covered vehicles on the same policy, one deductible applies per vehicle. The deductible is waived when any of the following applies:
- Subrogation recovery is 100% and includes the deductible
- Full Glass endorsement applies to a glass-only loss
- The insured is 0% at fault and the at-fault carrier accepts 100% liability (deductible advanced pending subro)
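
A minimal sketch of the per-vehicle deductible rule for a single occurrence. The function name and amounts are hypothetical; it assumes both vehicles carry the same deductible and that a loss below the deductible pays zero rather than offsetting the other vehicle.

```python
def net_payment(vehicle_losses, deductible, waived=False):
    """Hypothetical helper: one gross covered loss per vehicle, in whole dollars."""
    applied = 0 if waived else deductible
    # Assumption: each vehicle's payment is floored at zero independently.
    return sum(max(loss - applied, 0) for loss in vehicle_losses)


print(net_payment([4_200, 300], 500))               # 3700
print(net_payment([4_200, 300], 500, waived=True))  # 4500
```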

### 3.2 Actual Cash Value (ACV) Determination
ACV = Replacement Cost − Depreciation. For vehicles, ACV is established using the CCC ONE or Mitchell valuation platform, drawing on a minimum of three comparable vehicles within a 75-mile radius (150 miles for rural ZIPs). Condition adjustments must be supported by inspection photos. Add: prior aftermarket equipment with receipts (capped at $1,000 unless scheduled). Subtract: prior unrepaired damage at 50% of estimated repair cost.
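
The add and subtract adjustments can be sketched as follows. The sketch assumes the valuation platform has already produced a condition-adjusted value from the comparables and that scheduled equipment is added at the full receipt amount; the function name and amounts are hypothetical.

```python
from decimal import Decimal

UNSCHEDULED_EQUIPMENT_CAP = Decimal("1000")


def adjusted_acv(platform_value, equipment_receipts, prior_damage_estimate,
                 scheduled=False):
    """Hypothetical helper: platform_value comes from CCC ONE or Mitchell."""
    # Assumption: scheduled equipment is added at the full receipt amount.
    if scheduled:
        equipment = equipment_receipts
    else:
        equipment = min(equipment_receipts, UNSCHEDULED_EQUIPMENT_CAP)
    # Prior unrepaired damage is deducted at 50% of its repair estimate.
    return platform_value + equipment - prior_damage_estimate / 2


print(adjusted_acv(Decimal("18400"), Decimal("1600"), Decimal("1200")))  # 18800
```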

### 3.3 Depreciation Schedules — Parts
When paying on a repair basis, betterment/depreciation is applied to the following wear items:

| Part Category | Depreciation Method | Maximum Depreciation |
|---|---|---|
| Tires | Pro-rata by tread depth (2/32" = 100% worn) | 100% |
| Batteries | 20% per year of age | 80% |
| Exhaust systems | 10% per year after year 3 | 50% |
| Paint (full panel refinish) | 5% per year after year 5 | 40% |
| Convertible tops / upholstery | 10% per year | 70% |
| Suspension wear components | 8% per year after year 4 | 50% |

No depreciation is taken on sheet metal, structural components, glass, airbags, or safety restraint systems.
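
A minimal sketch of the schedule. The category keys and function names are hypothetical. It assumes age is counted in whole years, reads "after year N" as N years free of depreciation, and takes the new-tire tread depth as an input because the table does not state one.

```python
# Hypothetical keys -> (percent per year, years free of depreciation, maximum percent)
AGE_SCHEDULE = {
    "battery": (20, 0, 80),
    "exhaust": (10, 3, 50),
    "paint": (5, 5, 40),
    "top_or_upholstery": (10, 0, 70),
    "suspension": (8, 4, 50),
}
NO_DEPRECIATION = {"sheet_metal", "structural", "glass", "airbag", "restraint"}


def age_depreciation_pct(part, age_years):
    """Assumption: age_years is a whole number of completed years."""
    if part in NO_DEPRECIATION:
        return 0
    rate, free_years, maximum = AGE_SCHEDULE[part]  # KeyError for unlisted parts
    return min(rate * max(age_years - free_years, 0), maximum)


def tire_depreciation_pct(new_32nds, current_32nds):
    """Pro-rata over usable tread; 2/32 inch remaining counts as 100% worn."""
    worn = (new_32nds - current_32nds) / (new_32nds - 2)
    return 100 * min(max(worn, 0.0), 1.0)


print(age_depreciation_pct("exhaust", 5))  # 20
print(age_depreciation_pct("battery", 5))  # 80
print(tire_depreciation_pct(10, 6))        # 50.0
```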

### 3.4 Labor Rate Caps by Region
Labor is reimbursed at the prevailing rate for the repair market, not to exceed the following caps without supervisor override:

| Region | Body Labor | Refinish Labor | Mechanical Labor | Frame Labor |
|---|---|---|---|---|
| Region 1 (CA, NY, MA, WA, NJ) | $78/hr | $78/hr | $145/hr | $95/hr |
| Region 2 (TX, FL, IL, CO, AZ, GA) | $62/hr | $62/hr | $125/hr | $80/hr |
| Region 3 (all other states) | $54/hr | $54/hr | $110/hr | $72/hr |

Paint & materials (P&M) are calculated using the Mitchell refinish materials formula; manual P&M entries above $450 require an itemized invoice.
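
The labor caps reduce to a region lookup and a minimum, sketched below. The names and prevailing rates are hypothetical, and it is assumed that a supervisor override allows the full prevailing rate.

```python
REGION_1 = {"CA", "NY", "MA", "WA", "NJ"}
REGION_2 = {"TX", "FL", "IL", "CO", "AZ", "GA"}
CAPS = {  # dollars per hour
    1: {"body": 78, "refinish": 78, "mechanical": 145, "frame": 95},
    2: {"body": 62, "refinish": 62, "mechanical": 125, "frame": 80},
    3: {"body": 54, "refinish": 54, "mechanical": 110, "frame": 72},
}


def allowed_labor_rate(state, labor_type, prevailing_rate, override=False):
    """Hypothetical helper: hourly rate reimbursed for one labor type."""
    if override:
        # Assumption: a supervisor override lifts the cap entirely.
        return prevailing_rate
    region = 1 if state in REGION_1 else 2 if state in REGION_2 else 3
    return min(prevailing_rate, CAPS[region][labor_type])


print(allowed_labor_rate("TX", "body", 68))         # 62
print(allowed_labor_rate("OH", "mechanical", 105))  # 105
```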

### 3.5 Total Loss Threshold
A vehicle is deemed a total loss when the cost to repair (including supplement reserve of 10%) plus projected rental plus salvage handling exceeds the **Total Loss Formula (TLF)** threshold:

- **Standard TLF:** Repair cost ≥ 75% of ACV → total loss
- **Statutory states:** Use state-mandated threshold where higher (e.g., FL 80%, TX 100%, OK 60%, NC 75%)
- **Obvious total:** Burned, submerged above dash, or frame kinked beyond section limits → total regardless of formula

Upon total loss determination, settlement = ACV + applicable taxes and title fees − deductible − prior damage deduction. Salvage is retained by Acme unless owner-retained salvage is elected (deduct salvage bid from settlement; issue salvage title per state law).
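
A minimal sketch of the threshold test and the settlement arithmetic. The function names and amounts are hypothetical. It assumes the reserve, rental, and salvage handling all count toward the percentage test, leaves the choice of state threshold to the caller, and assumes prior damage is deducted only once (pass zero if the ACV already reflects the Section 3.2 subtraction).

```python
from decimal import Decimal


def is_total_loss(estimate, rental, salvage_handling, acv,
                  threshold=Decimal("0.75"), obvious_total=False):
    """Hypothetical helper: pass the applicable state threshold where one governs."""
    # Assumption: all three components count toward the test.
    exposure = estimate * Decimal("1.10") + rental + salvage_handling
    return obvious_total or exposure >= threshold * acv


def total_loss_settlement(acv, taxes_and_fees, deductible,
                          prior_damage=0, owner_retained_bid=0):
    # Assumption: prior_damage is zero when the ACV is already net of it.
    return acv + taxes_and_fees - deductible - prior_damage - owner_retained_bid


# Exposure is 13,200 + 600 + 300 = 14,100 against an ACV of 18,000.
print(is_total_loss(12_000, 600, 300, 18_000))                   # True
print(is_total_loss(12_000, 600, 300, 18_000, Decimal("0.80")))  # False
print(total_loss_settlement(18_000, 1_350, 500))                 # 18850
```

The same vehicle is a total loss at 75% ($13,500) but repairable at 80% ($14,400), so the threshold should be confirmed before the determination is made.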

### 3.6 Replacement Cost vs. ACV
Replacement Cost coverage (endorsement COV-RCV, available only on vehicles ≤3 model years old) pays the cost of a new vehicle of the same make/model without depreciation, capped at 110% of MSRP. RCV applies only to total losses; partial losses settle on a repair-cost basis.
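
The choice of settlement basis can be sketched as follows. The function name and prices are hypothetical, and the result is assumed to be the gross basis before deductible, taxes, and fees.

```python
from decimal import Decimal


def settlement_basis(total_loss, has_rcv, acv, repair_cost, new_price, msrp):
    """Hypothetical helper. Assumption: deductible, taxes, and fees are applied later."""
    if not total_loss:
        return repair_cost  # partial losses settle on repair cost
    if has_rcv:
        return min(new_price, msrp * Decimal("1.10"))  # capped at 110% of MSRP
    return acv


print(settlement_basis(True, True, 27_000, 0, 36_500, 32_000))   # 35200.00
print(settlement_basis(True, False, 27_000, 0, 36_500, 32_000))  # 27000
```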

### 3.7 Supplement Handling
Supplements (additional damage discovered after teardown) are approved only after re-inspection or receipt of photos clearly showing hidden damage adjacent to the original impact zone. Supplements exceeding 25% of the original estimate require a desk re-review; supplements exceeding 50% trigger a mandatory field re-inspection and total-loss re-evaluation under Section 3.5. All supplements must be requested by the shop **before** the supplemental repair is performed — after-the-fact supplements for work already completed are capped at $500 absent supervisor approval. Document every supplement with a revised estimate version in the estimating platform; do not overwrite the original.
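
A minimal sketch of the review tiers and the after-the-fact cap. The function names, labels, and amounts are hypothetical.

```python
def supplement_review(original_estimate, supplement_amount):
    """Hypothetical helper."""
    # Cross-multiplying avoids division; both thresholds are strict (>).
    if supplement_amount * 100 > original_estimate * 50:
        return "field re-inspection and total-loss re-evaluation"
    if supplement_amount * 100 > original_estimate * 25:
        return "desk re-review"
    return "re-inspection or photos"


def supplement_payable(amount, requested_before_repair, supervisor_approved=False):
    if requested_before_repair or supervisor_approved:
        return amount
    return min(amount, 500)  # after-the-fact cap


print(supplement_review(4_000, 1_200))   # desk re-review
print(supplement_payable(1_200, False))  # 500
```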

### 3.8 Subrogation & Recovery
When the insured is 50% or less at fault, open a subrogation feature at FNOL and place the adverse carrier on notice within 5 business days. Minimum economic threshold for pursuit is $500 net of deductible. Send the subrogation demand package (estimate, photos, police report, payment ledger) within 15 days of final payment. If the adverse carrier disputes liability, refer to Intercompany Arbitration (Arbitration Forums) when both carriers are signatories; file within the 1-year contractual limitation. Recovered funds are applied first to reimburse the insured's deductible pro-rata to the recovery percentage, then to indemnity. Do not release the adverse party or sign a property damage release without confirming all first-party payments (including rental and towing) are included in the demand.
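
The pro-rata allocation can be sketched as below. The function name and amounts are hypothetical, and defining the recovery percentage as recovered funds divided by indemnity paid plus deductible is an assumption.

```python
from decimal import Decimal, ROUND_HALF_UP


def allocate_recovery(recovered, indemnity_paid, deductible):
    """Hypothetical helper: return (to insured's deductible, to indemnity)."""
    # Assumption: recovery % = recovered / (indemnity paid + deductible), at most 100%.
    pct = min(recovered / (indemnity_paid + deductible), Decimal(1))
    to_insured = (deductible * pct).quantize(Decimal("0.01"), rounding=ROUND_HALF_UP)
    return to_insured, recovered - to_insured


insured_share, indemnity_share = allocate_recovery(
    Decimal("6000"), Decimal("7500"), Decimal("500"))
print(insured_share, indemnity_share)  # 375.00 5625.00
```

A 75% recovery returns 75% of the deductible to the insured; only a full recovery returns all of it.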

### 3.9 Salvage & Towing
Towing from the scene is covered under collision/comprehensive up to $250 without endorsement; amounts above require the Towing & Labor endorsement (COV-TOW). Storage charges are covered only from date of loss to the date Acme makes the vehicle available for pickup or issues a total-loss offer plus 3 business days — advise the insured in writing (CORR-STOR-01) that storage beyond that date is their responsibility. Salvage vehicles are assigned to the contracted salvage vendor (Copart primary, IAA secondary) within 2 business days of settlement; adjusters must clear personal property release with the insured before assignment.
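
A minimal sketch of the towing cap and the storage cutoff date quoted in CORR-STOR-01. The function names and dates are hypothetical. It counts the 3 business days from the total-loss offer, treats Monday through Friday as business days with no holiday calendar, and takes any COV-TOW limit as an input.

```python
from datetime import date, timedelta


def towing_payable(bill, limit=250):
    """Hypothetical helper: pass the endorsed limit when COV-TOW applies."""
    return min(bill, limit)


def storage_cutoff(total_loss_offer):
    """Last covered storage day after a total-loss offer."""
    day = total_loss_offer
    remaining = 3
    while remaining:
        day += timedelta(days=1)
        if day.weekday() < 5:  # Mon-Fri, holidays ignored
            remaining -= 1
    return day


print(towing_payable(410))                # 250
print(storage_cutoff(date(2024, 3, 14)))  # 2024-03-19
```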

### 3.10 Diminished Value
First-party diminished value is **not** covered under collision or comprehensive. Third-party diminished value claims are evaluated only in states recognizing the cause of action (GA, NC, and other states by case law). Use the 17c formula as a starting point: Base Loss of Value = 10% × NADA retail, then multiply by the damage modifier (0.00–1.00) and the mileage modifier (0.00–1.00).
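
A minimal sketch of the 17c starting figure. The function name, retail value, and both modifier values are hypothetical; this manual gives only the modifier ranges, so selecting them is left to the adjuster.

```python
from decimal import Decimal, ROUND_HALF_UP


def diminished_value_17c(nada_retail, damage_modifier, mileage_modifier):
    """Hypothetical helper: starting point only, for third-party claims."""
    for modifier in (damage_modifier, mileage_modifier):
        if not 0 <= modifier <= 1:
            raise ValueError("modifiers must be between 0.00 and 1.00")
    base_loss = nada_retail * Decimal("0.10")
    value = base_loss * damage_modifier * mileage_modifier
    return value.quantize(Decimal("0.01"), rounding=ROUND_HALF_UP)


# Illustrative (assumed) modifiers: 0.75 for damage, 0.60 for mileage.
print(diminished_value_17c(Decimal("24000"), Decimal("0.75"), Decimal("0.60")))  # 1080.00
```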

---

## Section 4: Exclusions & Denial Codes

All denials must cite the applicable exclusion code and quote the controlling policy language in the denial letter. The following are the standard exclusion codes:

| Code | Exclusion | Policy Form Ref. | Notes |
|---|---|---|---|
| **EXCL-01** | Intentional acts | PP-00-01 §A.8 | Damage intentionally caused by or at the direction of the insured. Requires SIU concurrence before denial. |
| **EXCL-02** | Racing / speed contest | PP-00-01 §A.12 | Any prearranged or organized racing, speed, demolition, or stunt activity. Track-day events are excluded even if "non-competitive." |
| **EXCL-03** | Unlicensed / excluded driver | PP-00-01 §A.3 | Operator had no valid license, a suspended license, or is a named excluded driver on the policy. Verify DMV status on date of loss. |
| **EXCL-04** | Wear, tear, mechanical breakdown | PP-00-01 §B.2 | Gradual deterioration, rust, corrosion, freezing, or mechanical/electrical failure not resulting from a covered peril. |
| **EXCL-05** | Commercial use on personal policy | PP-00-01 §A.6 | Vehicle used to carry persons or property for compensation (rideshare, delivery, courier) without commercial-use endorsement END-CU-22. |
| **EXCL-06** | DUI / controlled substance | PP-00-01 §A.9 | Operator under the influence per statutory definition. Applies to first-party physical damage only; liability payments may still be owed to third parties per state law. |
| **EXCL-07** | No coverage in force / lapsed policy | Declarations | Premium unpaid beyond grace period, policy cancelled or expired prior to date of loss. Verify with Underwriting before issuing. A lapsed policy reinstated by payment before the date of loss is in force from the reinstatement date forward; losses occurring inside the lapse gap remain excluded. |
| **EXCL-08** | Non-permissive use | PP-00-01 §A.4 | Vehicle operated without a reasonable belief of the owner's permission. Does not apply to resident family members. |
| **EXCL-09** | Nuclear, war, government seizure | PP-00-01 §B.7 | Standard catastrophic exclusions. |
| **EXCL-10** | Custom equipment not scheduled | PP-00-01 §B.4 | Aftermarket equipment beyond $1,000 aggregate not declared on the policy. |
| **EXCL-11** | Diminution in value (first-party) | PP-00-01 §B.9 | First-party DV is not a covered loss. |
| **EXCL-12** | Misrepresentation / fraud | PP-00-01 Conditions §3 | Material misrepresentation in the application or in the presentation of a claim. Voids coverage ab initio for the claim. Requires SIU and Claims Legal sign-off. |

### 4.1 Denial Procedure
Before issuing any denial: (1) confirm the facts supporting the exclusion are documented in the file with source (statement, police report, DMV record, inspection); (2) confirm the cited policy form and edition match the insured's declarations page; (3) run the denial past the authority matrix in Section 6.2; (4) generate the denial letter from the template library — free-typed denial letters are prohibited. Denials citing EXCL-03, EXCL-06, or EXCL-08 must attach the underlying evidence (MVR printout, toxicology summary, or theft report) to the file before the letter is released. Denials must be sent by first-class mail and, where the insured has opted in, by email; certified mail is required for EXCL-07 and EXCL-12.
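
The code-specific requirements in this section, the exclusion table, and Section 6.2 can be gathered into one lookup, sketched below. The names are hypothetical; pairing each evidence type with one code by list order, and sending certified mail in addition to first-class mail, are assumptions.

```python
# Assumption: evidence types map to the three codes in the order listed.
EVIDENCE = {
    "EXCL-03": "MVR printout",
    "EXCL-06": "toxicology summary",
    "EXCL-08": "theft report",
}
CONSULT = {
    "EXCL-01": ["SIU"],
    "EXCL-07": ["Underwriting"],
    "EXCL-12": ["SIU", "Claims Legal"],
}
COVERAGE_OPINION = {"EXCL-01", "EXCL-06", "EXCL-07", "EXCL-12"}
CERTIFIED = {"EXCL-07", "EXCL-12"}


def denial_checklist(code, email_opt_in=False):
    """Hypothetical helper: code-specific items to clear before release."""
    delivery = ["first-class mail"]
    if code in CERTIFIED:
        delivery.append("certified mail")  # assumption: in addition to first-class
    if email_opt_in:
        delivery.append("email")
    return {
        "evidence": EVIDENCE.get(code),
        "consult": CONSULT.get(code, []),
        "coverage_opinion_memo": code in COVERAGE_OPINION,
        "delivery": delivery,
    }


print(denial_checklist("EXCL-12")["consult"])  # ['SIU', 'Claims Legal']
```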

### 4.2 Appeals & Reconsideration
The insured or claimant may appeal any denial in writing within 60 days of the denial letter date. Appeals are logged under file activity code `APPEAL` and routed to a Senior Adjuster who did not handle the original decision. The reviewer must issue a written appeal decision within 21 days, either affirming the denial (with additional explanation addressing each point raised) or reversing and authorizing payment. A second-level appeal goes to the Claims Manager and is the final internal step; the response must include the state DOI contact information regardless of outcome.

**Partial denials:** When only a portion of the claim is excluded (e.g., mechanical failure caused a collision — collision damage covered, engine repair excluded under EXCL-04), issue a partial denial letter itemizing covered vs. excluded amounts.

---

## Section 5: Fraud Indicators & SIU Escalation

### 5.1 Fraud Indicator Scoring Rubric
Score each claim at FNOL and again at estimate review. Assign points per indicator present; a cumulative score of **6 or higher** requires mandatory SIU referral via form SIU-REF-1. Scores of 3–5 require supervisor review before payment.

| Indicator | Points |
|---|---|
| Loss reported >30 days after occurrence without documented reason | 2 |
| Policy incepted or coverage increased ≤30 days before loss | 3 |
| Prior claims frequency: ≥3 claims in 36 months on same policy or insured | 2 |
| Damage inconsistent with described facts (e.g., rear damage in claimed frontal collision) | 3 |
| No police report on theft, vandalism, or hit-and-run | 2 |
| Insured pushes for quick cash settlement, refuses inspection | 2 |
| Vehicle purchased ≤60 days before total-loss theft or fire | 3 |
| All damage is pre-existing per CARFAX/prior photos | 4 |
| Claimant/insured is evasive, contradictory, or coached in recorded statement | 2 |
| Medical treatment grossly disproportionate to impact severity (MIST claim) | 2 |
| Same body shop, clinic, or attorney appears in ≥3 flagged claims in 12 months | 3 |
| Receipts, title, or documents show signs of alteration | 4 |
| Insured has financial distress indicators (bankruptcy, repossession notice on file) | 1 |
| VIN inconsistencies between title, dash plate, and door jamb | 4 |

### 5.2 Mandatory SIU Referral Triggers (regardless of score)
- Any theft or fire total loss with vehicle value >$25,000
- Any claim where EXCL-01 (intentional) or EXCL-12 (fraud) denial is contemplated
- Staged-accident pattern match from ISO ClaimSearch or NICB alert
- Owner-give-up indicators: vehicle recovered stripped in <72 hours, keys in ignition, insured behind on payments
- Any claim where an involved party is on the internal Watch List
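
Sections 5.1 and 5.2 combine into a single routing decision, sketched below. The point values come from the rubric; the indicator keys, function names, and routing labels are hypothetical, and each indicator is assumed to count at most once.

```python
# Hypothetical keys, one per rubric row in Section 5.1.
POINTS = {
    "late_report": 2,
    "recent_inception_or_increase": 3,
    "prior_claims_frequency": 2,
    "damage_inconsistent": 3,
    "no_police_report": 2,
    "pushes_cash_refuses_inspection": 2,
    "recent_purchase": 3,
    "all_damage_preexisting": 4,
    "evasive_statement": 2,
    "disproportionate_treatment": 2,
    "repeat_vendor": 3,
    "altered_documents": 4,
    "financial_distress": 1,
    "vin_inconsistency": 4,
}


def fraud_score(indicators):
    # Assumption: set() ensures each indicator counts at most once.
    return sum(POINTS[name] for name in set(indicators))


def route_claim(indicators, mandatory_trigger=False):
    """mandatory_trigger is True when any Section 5.2 condition is met."""
    score = fraud_score(indicators)
    if mandatory_trigger or score >= 6:
        return "SIU referral"
    if score >= 3:
        return "supervisor review"
    return "normal handling"


flags = ["recent_inception_or_increase", "no_police_report"]
print(route_claim(flags))                           # supervisor review
print(route_claim(flags + ["financial_distress"]))  # SIU referral
```

One added point moves the example from 5 to 6, so the re-score at estimate review can change the routing set at FNOL.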

### 5.3 SIU Handling Rules
Once referred, the field adjuster **must not** issue payment, take a final recorded statement, or send a denial without SIU written concurrence. SIU has 14 calendar days to accept or return the referral. If SIU accepts, the claim is placed in status `HOLD-SIU` and regulatory-clock extensions must be requested per Section 8.

### 5.4 Examination Under Oath (EUO)
An EUO is a formal, sworn examination of the insured conducted by Claims Legal or retained counsel, authorized under the policy's Duties After Loss condition. Request an EUO when: SIU score ≥8; documentary evidence is materially inconsistent; or the loss exceeds $40,000 with any single 3-point indicator present. The EUO demand letter (CORR-EUO-01) must give at least 14 days' notice, offer at least two date options, and list the documents the insured must bring (title, finance contract, phone records, bank statements for 90 days pre-loss, all keys). An insured's unexcused failure to appear after two properly noticed EUO dates is a breach of policy conditions and supports denial — but only with Claims Legal written concurrence. EUO transcripts are privileged work product; do not share with claimants or third parties.
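
A minimal sketch of the three EUO request conditions. The function name and figures are hypothetical.

```python
def euo_indicated(indicator_points, loss_amount, documents_inconsistent=False):
    """Hypothetical helper: indicator_points holds the points for each indicator present."""
    score = sum(indicator_points)
    # Any single 3-point indicator meets the single-indicator test.
    serious_indicator = any(points == 3 for points in indicator_points)
    return (score >= 8
            or documents_inconsistent
            or (loss_amount > 40_000 and serious_indicator))


print(euo_indicated([3], 45_000))        # True
print(euo_indicated([2, 2, 2], 45_000))  # False
print(euo_indicated([4, 4], 5_000))      # True
```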

### 5.5 NICB & Law Enforcement Coordination
SIU is the sole point of contact with the National Insurance Crime Bureau and law enforcement. Field adjusters do not contact police detectives directly regarding fraud suspicion. When SIU confirms probable fraud, SIU files the state fraud bureau referral (mandatory in CA, FL, NJ, NY, MA within 60 days of determination) and NICB questionable-claim submission. A fraud denial under EXCL-12 may be issued before criminal resolution, but any reference to criminal proceedings in customer correspondence must be pre-approved by Claims Legal.

---

## Section 6: Authority Limits & Approval Matrix

### 6.1 Payment Authority
Authority is measured against **gross indemnity** on the claim (all features combined), not net of deductible.

| Role | Indemnity Authority | Reserve Authority | Expense Authority |
|---|---|---|---|
| Adjuster I | $7,500 | $15,000 | $1,000 |
| Adjuster II | $15,000 | $30,000 | $2,500 |
| Senior Adjuster | $50,000 | $100,000 | $5,000 |
| Claims Supervisor | $100,000 | $200,000 | $10,000 |
| Claims Manager | $150,000 | $300,000 | $25,000 |
| Regional Claims Director | $500,000 | $1,000,000 | $75,000 |
| Large Loss Committee | Unlimited | Unlimited | Unlimited |

### 6.2 Escalation Rules
- Any single payment exceeding role authority requires **written approval** from the next level up in ClaimCenter before check issuance.
- The Large Loss Committee (Claims VP, Claims Legal, Actuarial, Regional Director) must review any claim reserved >$500,000, any claim with extra-contractual (bad faith) exposure, and any fatality.
- Authority is **reduced by 50%** for any claim with an SIU score ≥3 until SIU clears the file.
- Coverage denials (full denial of a claim feature) require Senior Adjuster or above, plus a Coverage Opinion memo on file for denials citing EXCL-01, EXCL-06, EXCL-07, or EXCL-12.
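
The indemnity column in Section 6.1 and the 50% reduction can be sketched as a search for the lowest role with sufficient authority. The function name and amounts are hypothetical, an amount exactly equal to a limit is assumed to be within authority, and the separate Large Loss Committee review triggers are not modeled.

```python
INDEMNITY_AUTHORITY = [  # ascending order, from Section 6.1
    ("Adjuster I", 7_500),
    ("Adjuster II", 15_000),
    ("Senior Adjuster", 50_000),
    ("Claims Supervisor", 100_000),
    ("Claims Manager", 150_000),
    ("Regional Claims Director", 500_000),
]


def lowest_role_with_authority(gross_indemnity, siu_score=0, siu_cleared=False):
    """Hypothetical helper: gross_indemnity covers all features, before deductible."""
    reduced = siu_score >= 3 and not siu_cleared
    for role, limit in INDEMNITY_AUTHORITY:
        effective = limit / 2 if reduced else limit
        if gross_indemnity <= effective:  # assumption: equal to the limit is allowed
            return role
    return "Large Loss Committee"  # unlimited authority


print(lowest_role_with_authority(12_000))               # Adjuster II
print(lowest_role_with_authority(12_000, siu_score=4))  # Senior Adjuster
```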

### 6.3 Reserve Adequacy
Reserves must reflect probable ultimate exposure, not best-case. Reserves are reviewed at 30/60/90 days and at any adverse development. Stair-stepping (repeated small reserve increases to avoid authority triggers) is prohibited and audited monthly.

---

## Section 7: Customer Communication Templates

Use the following approved language blocks. Do not alter bracketed regulatory text. Full templates are in the Correspondence Library (CORR-LIB-24).

### 7.1 Acknowledgment of Claim (Template ACK-01)
> "We have received your claim reported on [DATE OF FNOL] regarding a loss occurring on [DATE OF LOSS]. Your claim number is [CLAIM #]. Your adjuster is [NAME], who can be reached at [PHONE/EMAIL]. We will complete our investigation and advise you of our coverage decision within the timeframe required by your state."

### 7.2 Request for Information (Template RFI-03)
> "To continue our evaluation of your claim, we need the following documents: [LIST]. Please provide these within 15 days of this letter. Failure to provide requested documentation may delay resolution and, where permitted by your policy, may affect coverage. [Insert state-specific cooperation clause language.]"

### 7.3 Payment / Approval (Template PAY-02)
> "We have completed our review and have approved payment in the amount of $[AMOUNT], representing [DESCRIPTION: e.g., cost of repair less your $500 collision deductible]. Payment has been issued to [PAYEE] on [DATE]. If you or your repair facility identify additional damage related to this loss, please contact your adjuster before repairs are performed."

### 7.4 Partial Denial (Template DEN-PART-01)
> "We have approved $[COVERED AMOUNT] for the covered portion of your loss. However, we are unable to pay $[EXCLUDED AMOUNT] for [ITEM], because [plain-language reason]. This determination is based on the following policy provision: '[QUOTE POLICY LANGUAGE]' (Exclusion [EXCL-CODE]). You have the right to appeal this decision as described below."

### 7.5 Full Denial (Template DEN-FULL-01)
> "After careful review, we must respectfully deny coverage for this claim. Our investigation determined that [factual basis]. Your policy excludes coverage for this loss under [EXCL-CODE]: '[QUOTE POLICY LANGUAGE].' [Insert state-mandated appeal rights and DOI contact paragraph — CORR-LIB-24 Appendix B.] This denial does not waive any other policy terms, conditions, or defenses."

### 7.6 Total Loss Settlement Offer (Template TL-04)
> "We have determined your vehicle to be a total loss. Based on market valuation of comparable vehicles in your area, the Actual Cash Value of your [YEAR MAKE MODEL] is $[ACV]. Adding sales tax of $[TAX] and title/registration fees of $[FEES], and subtracting your deductible of $[DED], our settlement offer is $[NET]. A copy of the valuation report is enclosed. Please sign and return the enclosed Power of Attorney and title documents."

### 7.7 Reservation of Rights (Template ROR-01)
> "We are investigating this claim under a reservation of rights. This means we have identified a question as to whether coverage applies, specifically regarding [ISSUE]. We will continue to investigate and defend as appropriate, but we reserve the right to deny coverage, withdraw from defense, or seek reimbursement if it is determined that coverage does not apply. This letter is not a denial."

---

## Section 8: Regulatory & Timeline Requirements

### 8.1 Unfair Claims Practices — General Standards
All handling must comply with the NAIC Unfair Claims Settlement Practices Model Act as adopted in each state. Core obligations: acknowledge claims promptly, investigate promptly and fairly, affirm or deny coverage within a reasonable time, offer fair settlement when liability is reasonably clear, and provide a written explanation for any denial citing specific policy language.

### 8.2 State Timeline Matrix
The table below reflects the strictest deadlines for high-volume states. Where the insured's state is not listed, apply the **default row**. All days are calendar days from receipt unless noted.

| State | Acknowledge FNOL | Begin Investigation | Accept/Deny Decision | Pay After Acceptance | Status Letter Interval |
|---|---|---|---|---|---|
| CA | 15 days | 15 days | 40 days from proof of claim | 30 days | Every 30 days |
| TX | 15 days | 15 days | 15 business days from all docs | 5 business days | n/a (statutory) |
| FL | 14 days | Upon receipt | 90 days | 20 days | Every 30 days |
| NY | 15 business days | 15 business days | 15 business days from proof | 5 business days | Every 90 days |
| IL | 15 days | 30 days | 60 days | 30 days | Every 60 days |
| GA | Prompt | Prompt | 60 days from proof | 10 days | Every 60 days |
| PA | 10 days | 30 days | 15 days from proof | Prompt | Every 45 days |
| MI | Prompt | Prompt | 60 days (PIP: 30 days) | 30 days | Every 30 days |
| **Default** | 15 days | 15 days | 30 days from proof | 10 days | Every 30 days |
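
A minimal sketch of the Accept/Deny Decision column, showing the calendar versus business day distinction and the default row. The names and dates are hypothetical. The caller supplies the clock start the table specifies for that state, and business days are assumed to be Monday through Friday with no holiday calendar.

```python
from datetime import date, timedelta

# state -> (days, counted as business days?)
DECISION_WINDOW = {
    "CA": (40, False), "TX": (15, True), "FL": (90, False), "NY": (15, True),
    "IL": (60, False), "GA": (60, False), "PA": (15, False), "MI": (60, False),
}
DEFAULT_WINDOW = (30, False)


def decision_deadline(state, clock_start, pip=False):
    """Hypothetical helper: clock_start is proof, all docs, or receipt per the table."""
    days, business = DECISION_WINDOW.get(state, DEFAULT_WINDOW)
    if state == "MI" and pip:
        days = 30
    if not business:
        return clock_start + timedelta(days=days)
    day = clock_start
    while days:
        day += timedelta(days=1)
        if day.weekday() < 5:  # assumption: Mon-Fri, holidays ignored
            days -= 1
    return day


start = date(2024, 3, 1)
print(decision_deadline("CA", start))  # 2024-04-10
print(decision_deadline("TX", start))  # 2024-03-22
print(decision_deadline("OH", start))  # 2024-03-31
```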

### 8.3 Clock Management Rules
- The "proof of claim" clock starts when **all** documentation reasonably necessary to decide the claim has been received — not at FNOL. Document each RFI and each receipt in the file notes to establish the clock.
- If unable to accept or deny within the statutory window, send a written status/delay letter citing the specific reason and the additional time needed, and diary the file for the next interval.
- SIU referral does **not** automatically toll the statutory clock. Request an extension in writing and, where required (CA, NY), notify the insured that the claim is under investigation.
- Interest penalties accrue on late payments in TX (18% annual), FL (statutory rate), NY (2%/month on PIP), and MI (12% on PIP). Late-payment interest is coded to expense, not indemnity, and is reportable on the adjuster's quality scorecard.
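
The late-payment rates listed above can be sketched as an estimate of interest exposure. The names and amounts are hypothetical. Simple interest, a 365-day year, a 30-day month for NY, and reading the MI 12% as annual are all assumptions; FL is omitted because its statutory rate is not stated in this manual.

```python
from decimal import Decimal, ROUND_HALF_UP

# Assumed day counts: state -> (rate per period, days per period)
LATE_INTEREST = {
    "TX": (Decimal("0.18"), 365),
    "NY": (Decimal("0.02"), 30),   # PIP only
    "MI": (Decimal("0.12"), 365),  # PIP only; assumed annual
}


def late_interest(state, amount, days_late):
    """Hypothetical helper. Assumption: simple interest, prorated daily."""
    rate, period_days = LATE_INTEREST[state]
    interest = amount * rate * days_late / period_days
    return interest.quantize(Decimal("0.01"), rounding=ROUND_HALF_UP)


print(late_interest("TX", Decimal("10000"), 73))  # 360.00
print(late_interest("NY", Decimal("10000"), 45))  # 300.00
```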

### 8.4 Record Retention
All claim files, including photos, estimates, correspondence, and recorded statements, are retained for 7 years after closure. BI claims involving a minor are retained for 10 years, measured from the minor's 18th birthday. Litigation-hold notices override standard retention and suspend all destruction.
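
A minimal sketch of the retention date. The function names and dates are hypothetical; the date helper rolls February 29 forward to March 1 in a non-leap year.

```python
from datetime import date


def add_years(day, years):
    try:
        return day.replace(year=day.year + years)
    except ValueError:
        # Feb 29 rolls forward to Mar 1 in a non-leap year.
        return date(day.year + years, 3, 1)


def retain_until(closed, minor_birth_date=None, litigation_hold=False):
    """Hypothetical helper: None means destruction is suspended."""
    if litigation_hold:
        return None
    standard = add_years(closed, 7)
    if minor_birth_date is None:
        return standard
    # 18th birthday plus 10 years.
    return add_years(minor_birth_date, 18 + 10)


print(retain_until(date(2024, 6, 30)))                    # 2031-06-30
print(retain_until(date(2024, 6, 30), date(2015, 4, 2)))  # 2043-04-02
```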

### 8.5 Complaint Handling
Any written complaint from an insured, claimant, attorney, or Department of Insurance must be logged in the Complaint Register within 24 hours and escalated to the Claims Supervisor. DOI complaints require a written response within the timeframe stated in the DOI letter (typically 15–21 days) and must be reviewed by Claims Compliance before sending.

---

*End of Manual — Revision 2024.3. Direct questions to Claims Technical Unit, ext. 4400.*
